In this lesson

By the end, you'll be able to:
  • Define generative AI and explain how it differs from other types of AI
  • Recognize the key characteristics and technological foundations of generative AI
  • Identify major capabilities and limitations of current generative AI

What is generative AI?

AI capabilities and limitations · 12 min

Summary

This video introduces generative AI: what it is, how it works at a high level, and what that means for how you use it. You'll see why AI can discuss almost any topic, why it sometimes sounds confident when it's wrong, and how understanding its capabilities and limitations makes you a better collaborator.

Key takeaways

  • Generative AI creates new content (text, images, code) rather than just retrieving or analyzing existing data.
  • AI is trained on massive amounts of text and refined to follow instructions. That breadth is why it can discuss almost any topic, and because it learns to produce plausible text, it can also sound confident when it's wrong.
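  • Current capabilities include versatility across tasks, conversational awareness (keeping track of what was said earlier in a chat), and the ability to connect with external tools.
  • Current limitations include knowledge cutoff dates (the point where the training data ends), hallucinations (plausible but false statements), context window constraints (how much text it can consider at once), and difficulty with complex reasoning.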
  • The most effective applications combine human and AI strengths. Humans provide the critical thinking, judgment, creativity, and ethical oversight that AI can't.
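A toy model can make a few of these takeaways concrete. The sketch below is a simple word-counting predictor, not how Claude or any modern system is built: it only counts which word tends to follow the last few words it can see. The three training sentences, the function names, and the `window` setting (a stand-in for a context window) are all hypothetical. Even so, it suggests how a model can produce a new, fluent sentence that is false.

```python
from collections import Counter, defaultdict

END = "<end>"  # marks the end of a training sentence

# Hypothetical training data: every sentence here is true.
CORPUS = [
    "the capital of france is paris",
    "the capital of france is paris",
    "the capital of italy is rome",
]


def train(sentences, window):
    """Count which word follows each run of `window` words."""
    counts = defaultdict(Counter)
    for sentence in sentences:
        words = sentence.split() + [END]
        for i in range(window, len(words)):
            counts[tuple(words[i - window:i])][words[i]] += 1
    return counts


def generate(counts, prompt, window, max_words=10):
    """Extend the prompt by repeatedly picking the most common next word."""
    words = prompt.split()
    for _ in range(max_words):
        # Assumption: the model sees only the last `window` words.
        context = tuple(words[-window:])
        if context not in counts:
            break  # this context never appeared in training
        next_word = counts[context].most_common(1)[0][0]
        if next_word == END:
            break
        words.append(next_word)
    return " ".join(words)


prompt = "the capital of italy"
print(generate(train(CORPUS, 1), prompt, 1))  # the capital of italy is paris
print(generate(train(CORPUS, 2), prompt, 2))  # the capital of italy is rome
```

With a one-word window, the model has lost sight of "italy" by the time it finishes the sentence, so it picks the word that most often followed "is". Nothing in the output marks the first answer as less reliable than the second, which is why human verification matters.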

Exercises

Testing the edges

Build a firsthand sense of what AI does well and where it falls down, using a topic you can verify yourself.

Pick a topic you know cold (one where you'd spot an error instantly) and open a chat with Claude. Run these three quick tests, jotting a few notes as you go:

  1. Versatility. Ask Claude to explain your topic three ways in one response: for a 2nd grader, a 7th grader, and a new teacher. Did each version fit its audience? Push it on the part of your topic that's trickiest to explain.
  2. Hallucination. Ask for 2–3 specific resources (a book, a video, a curriculum) for teaching your topic. Spot-check at least one. Does it exist?
  3. Knowledge cutoff + reasoning. Ask something time-sensitive or local (this year's testing window, a recently revised standard). Does it flag that its information may be out of date, or present stale info as current? Then ask it to clear up a common misconception about your topic. Does it tackle the real confusion, or just restate the fact?

Lesson reflection

  • Now that you understand how AI works, from its training data to its tendency to sound confident when wrong, name one task you'll hand off to it and one where you'll verify its output.

What's next

In the next lesson, we'll start to explore the Description-Discernment loop.