You've reached the final quiz for AI Fluency for pK–12 Educators. Its 8 questions revisit what AI Fluency means and where generative AI falls short, what each of the 4Ds looks like in everyday classroom and school scenarios, and how to protect student data when you use AI tools. A score of 80% or higher passes. Once you pass, your completion badge is added to your account, where you can view it and share a verifiable link.
Course Quiz
Quiz · 6 min