In this lesson

By the end, you’ll be able to:
  • Use Description skills to guide AI in creating differentiated instructional materials
  • Use Discernment skills to evaluate AI-generated materials for accuracy, reading level, and alignment to your learning objectives

Creating high-quality AI outputs in your teaching practice

Creating high-quality AI outputs · 10 min

This video walks through the Description-Discernment loop. You'll watch Ms. Okafor, a 7th-grade science teacher, use AI to draft a differentiated informational text for a wide range of readers, then apply her content expertise to evaluate and revise the result. You'll see how specific context, iterative feedback, and pedagogical judgment turn a generic AI draft into something that fits a real classroom.

The Description ↔ Discernment loop

Fluent AI use happens in a tight loop: you describe what you want, the model responds, you discern what's useful, and you describe again, sharper this time.

  • Description: Communicate your vision so the model can act on it. Describe what good looks like through clear, specific prompting.
  • Discernment: Judge what came back for quality, relevance, and bias, then feed that judgment forward so your next prompt is sharper.

[Diagram: the inner loop between Prompt and Refine]

Quick check

Up front, you tell AI that your students read below grade level and need key vocabulary defined in context. Which move is that: Description or Discernment?

Key takeaways

  • Effective Description provides specific context. The more you share about yourself, your students' needs, and your teaching habits, the better the output will fit.
  • Discernment isn't optional. Evaluate outputs, especially when accuracy matters: flag claims to verify or ask for citations.
  • The loop is iterative. Your first prompt rarely nails it; refine using what each response teaches you.
  • AI accelerates your work but doesn't replace your expertise. You're still the decision-maker.
  • Upload past materials. Your unit plans, rubrics, or strong examples help AI match your voice and rigor.

Exercises

Differentiated materials challenge

Apply Description and Discernment to create a piece of differentiated instructional material for a real upcoming lesson, just like Ms. Okafor did.

Part I: Describe

  1. Pick something you actually need and will use. Some ideas: a read-aloud with discussion questions, a leveled text, a math station, a visual support, a practice set, or a center activity.
  2. Draft a Description prompt that names the standard or learning target it supports, the range of learners in your room, at least one specific accommodation need, and what students will do with it.

Part II: Discern

  1. Share your prompt with an AI tool and review the output against Ms. Okafor's Discernment checklist:
    • Is the content accurate for your subject area?
    • Did it land at the right level for your learners, with key vocabulary or concepts introduced and supported?
    • Does it support what students will do with it and where the lesson needs to go?
    • Would anything land badly with your specific students?
  2. Write one concrete revision prompt (not "make it better," but something like "shorten the steps in the center directions and add a picture cue for each one"), submit it, and compare the revision to the original.

Stretch goal: Build your revised material into a polished, student-facing product (lesson guide, center, project, worksheet) with clear directions, objectives, scaffolds, and a check for understanding. Keep running the Description-Discernment loop until it's something you'd stand behind.

Lesson reflection

  • How did giving AI rich context about your students and goals change its output, compared to a generic request?
  • What's one discernment check you'll always run before putting an AI-made material in front of students?

What's next

In the next lesson, we'll put Delegation and Diligence into practice with a data-analysis scenario. This includes how to decide what AI should touch, how to protect student information, and how to validate results before you trust them.