In this lesson

By the end, you’ll be able to:
  • Apply Delegation and Diligence to decisions about student data
  • Reflect on your values and identify the ethical concerns that matter most to you
  • Draft personal ethical commitments for AI use in your practice

Ethics & AI

Ethics & responsible AI use · 10 min

This video walks through the Delegation-Diligence loop. You'll watch Ms. Okafor, a 7th grade science teacher, use AI to work with data and improve her instruction. You'll see how validating results and handling student data carefully help keep AI use responsible and ethical.

The Delegation ↔ Diligence loop

The outer loop frames every AI interaction. Upfront, you decide what's right to hand off: the right task, the right tool, the right data. Afterward, you take responsibility for what comes back.

  • Delegation: Decide what's worth handing to AI in the first place.
  • Diligence: Verify, attribute, and own the final product.

[Diagram: Outer loop, labeled "Hand off" and "Validate"]

  • Decide what's right to hand off. Decide upfront: the right task, tool, and data to bring to AI, and what stays with you.
  • Own what comes back. Verify against what you know, be transparent about AI's role, and stand behind the result.

Quick check

You decide which parts of your data work are safe to hand to AI, and which must stay with you. Which move is that?

Key takeaways

  • Data protections like FERPA apply to AI tools. Use only district-approved tools for anything with student information.
  • Responsible AI use takes pedagogical judgment. You'll navigate gray areas policy doesn't cover.
  • Your values already guide your teaching. Connect them to AI: decide what you won't delegate and what "useful" means.
  • Ethical AI use is continuous. Revisit your commitments as students, context, and tools change.

Exercises

Articulate your ethical line as an educator

Using AI responsibly isn't just about following rules; it's about ethical judgment in the gray areas where policy gives no clear answer. Name the concerns that matter most to you and turn them into commitments you can keep.

Part I: Name the ethical tensions

Think about your role as an educator and the students you serve. Choose one or two concerns, from the list below or of your own, that feel most important or most unresolved for you right now. Jot a quick note on why each one matters in your context.

  • Dependency: When might reliance on AI replace thinking students need to do themselves?
  • De-socialization: When could AI displace human interaction, collaboration, or relationship-building?
  • Bias: When might AI reinforce narrow perspectives, stereotypes, or existing inequities?
  • Student agency: Who controls how AI is used: the student, the educator, or the system?
  • Equity of access: Who benefits from AI, and who may be excluded due to access or resources?
  • Environmental impact: How does the energy use, compute demand, or scale of AI systems factor into your ethical decisions?

Part II: Draft your ethical commitments

Turn the tension(s) you named into commitments and add them to your context document from The 4D Framework lesson. Keeping your chosen concern(s) in mind, complete these in your own words:

  1. To protect against that concern, I will not delegate decisions related to: (e.g., final judgment, relational feedback, high-stakes evaluation)
  2. AI is useful in my practice when, without worsening the tension I named, it helps me or my students: (e.g., practice, explore ideas, get unstuck)
  3. When I'm unsure whether an AI use is ethical, I will: (e.g., pause, consult a colleague, review district guidance, pilot cautiously)

You've just drafted a personal ethical stance, something no tool can do for you. Revisit it as your students, context, and tools change.

Lesson reflection

  • What's one concrete change you'll make to how you handle data with AI, and which tools are actually approved for that data?
  • Think about the data work you do most regularly: analyzing student performance, reviewing attendance, interpreting survey results. Where in that process do you think AI could genuinely help, and where do you think human judgment is too important to hand off?

What's next

In the next lesson, we'll explore how AI models differ, and you'll build a personal AI value document: the intentions, principles, and boundaries that define how you work with AI.