Claude Academy
Lesson 4 of 10 · AI Fluency for pK–12 Educators
Explore!
Lesson 4 · 1 min
How this course was made
  How this course was made
Introduction and AI Fluency framework
  Welcome to AI Fluency for educators
  The 4D Framework
  Explore!
How AI works
  AI capabilities and limitations
Using AI responsibly
  Creating high quality AI outputs
  Ethics & responsible AI use
  AI's constitution, pedagogy, and you
Putting it all together
  Tying it all together
Conclusion and badge
  Closure and enrichment
  Course Quiz
  Completion badge