This course is the result of a partnership between Anthropic and Teach For America. It draws on research with pK–12 educators about their actual needs, concerns, and aspirations for AI adoption.

About Teach For America

Teach For America is a leadership development organization for those who want to co-create a more just world alongside young people in their communities. Its mission is to find, develop, and support extraordinary leaders to transform education and expand opportunity for all children. With a network of over 72,000 alumni, Teach For America works to ensure every child has the foundation to learn, lead, and thrive.

Course Development Process

Teach For America played a central role in shaping this course. The organization contributed real classroom examples, applied pedagogical expertise to ensure the material reflects how educators actually teach and learn, and piloted exercises directly with teachers to gather concrete feedback. This partnership reflects a shared commitment to expanding AI Fluency and empowering educators to use AI effectively, efficiently, ethically, and safely in their teaching practice.