In this lesson

By the end, you'll be able to:
  • Explain how the AI Fluency Framework (4Ds) applies to your work
  • Define each of the 4Ds: Delegation, Description, Discernment, and Diligence

Introducing the 4D Framework for AI Fluency

Introducing the 4D Framework for AI Fluency · 7 min

This video introduces the 4D Framework (Delegation, Description, Discernment, and Diligence) and explains how each competency applies to the daily work of PK–12 educators. You'll see how the framework maps to tasks you already do, from lesson planning to parent communication.

Key takeaways

  • The Delegation-Diligence loop guides higher-level decisions about when to use AI.
    • Delegation means deciding which work humans should do and which work AI should do.
    • Diligence means taking responsibility for how you use AI.
  • The Description-Discernment loop guides effective day-to-day interactions.
    • Description means communicating effectively with AI systems.
    • Discernment means critically evaluating AI's work.
  • You already do this. Description draws on the skills you use in lesson planning (defining outputs, steps, and success criteria). Discernment closely resembles evaluating student work and curriculum materials. These skills transfer directly; only the collaborator is new.

Exercises

Build your context document

You'll use this document to give AI context about you throughout the course, expanding it as you learn how you want to use AI in your practice. It starts with what matters most: your values.

  1. Start with your values (5 min, in your own notes). Both your teaching and your judgment about AI are grounded in what you value. Jot down:
    • What you most want students to become because of your teaching (e.g., independent thinkers, collaborators, ethical decision-makers, confident learners).
    • Your most ambitious goal for your classroom.
    • Which of those goals could be undermined if AI is used carelessly.
    • One way AI might free up your time for higher-impact work.
  2. Open a conversation with AI. Tell it you're an educator building a context document for future AI collaborations, and share your notes from step 1. Then ask it to interview you about your role, students, constraints, and goals, and about the values you want guiding your AI use. Keep it conversational, and don't include any student-identifying details.
  3. Ask AI to synthesize. Have it create a short, reusable context document that leads with your core values, followed by your role, students, and goals. Review it, fix what's wrong, and save it where you'll find it again, since you'll reuse and expand it throughout the course.
  4. Tag it to the 4Ds. Skim your finished document and mark which of your values, concerns, or goals map to Delegation, Description, Discernment, or Diligence.

Lesson reflection

  • Were you surprised by which competency showed up most in your document? What does that tell you about your current relationship with AI?
  • The 4Ds build on skills you already use as a teacher. Which comes most naturally, and which will take the most intention with AI?

What's next

In the next lesson, we'll look more closely at AI's capabilities and limits to build a foundation for the rest of the course.