Tying it all together
Video · 8 min
This video walks through an end-to-end 4D workflow on a real teaching task, showing how Delegation, Description, Discernment, and Diligence play out in practice, with the adjustments and course corrections that real work requires. You'll see what it looks like when an educator stays in the driver's seat: deciding what AI touches, shaping how it responds, evaluating what comes back, and taking full ownership of the final output. By the end, the four Ds won't feel like a framework you're following. They'll feel like how you work.
Key takeaways
- The full 4D workflow can be applied to the work you do every day.
- You belong in the loop. The work isn't "done" when the AI finishes.
- The skill you build here is owning the process, not the output.
- The 4Ds become invisible when they're used well.
Exercises
End-to-end 4D workflow
You've practiced each of the four Ds separately. Now put them together on a real task from your own work. The goal: a completed, usable output you own, and a record of how you got there.
Part I: Choose your task (in your own notes)
Pick a real, substantive task from your own work, due in the next week or two, that AI might genuinely help with. Before you start, note what "done" looks like, which parts AI can help with, and which parts stay yours. Then confirm that you've stripped out any student, staff, or personnel data and picked an appropriate tool.
Part II: Run the full workflow
Work through the task with AI, taking notes as you go:
- What did you ask AI to do, and how did you frame it? Did you revise your prompt?
- What did the output get right? What was wrong, thin, or missing?
- What did you keep, change, or throw out, and why?
- What did you add that only you could provide?
- Would you put your name on the final output? Do you need to be transparent with anyone about how it was produced?
Part III: Debrief (in your own notes)
With a completed output in hand, reflect:
- How did each competency (Delegation, Description, Discernment, Diligence) play out? Where did you loop back or change course?
- Which Part II question did you write the most about, and which felt hardest? What does that tell you about where your instincts are strongest, and where you still have room to grow?
Bring your notes to a colleague and debrief together. The aim is to share processes, not to compare outputs.
Lesson reflection
- Looking back at the full workflow you just ran, where did the process feel natural, and where did it still feel effortful or uncertain? What does that tell you about where you still want to grow?
- At the start of this course, how would you have described your relationship to AI tools? How would you describe it now, and what specifically changed?
What's next
In the next lesson, we'll close out the course with a final build exercise and resources for continuing your practice.